# Welcome
Source: https://claude.com/docs/index

Connect Claude to your tools, teach it how your team works, and put it to work in Slack, on your desktop, in Microsoft 365, or through the Claude API.

Claude.ai documentation

# What do you want to do with Claude?

- Connect my apps and data: [Connectors](/docs/connectors/getting-started)
- Teach Claude to do tasks my way: [Skills](/docs/skills/overview)
- Give Claude a goal and check back: [Cowork](/docs/cowork/overview)
- Put Claude to work in my Slack: [Claude Tag](/docs/claude-tag/overview)
- Analyze literature and data: [Claude Science](/docs/claude-science-in-claude/overview)
- Draft decks, emails, and docs: [Claude for M365](/docs/office-agents/overview)

To start a chat or get back to your chats, open [claude.ai](https://claude.ai).

[Browse all products](#products)

## All products

- **Connectors:** Give Claude access to your tools and data in Google Drive, GitHub, Slack, Microsoft 365, or any MCP server. [Browse connectors](/docs/connectors/getting-started)
- **Skills:** Teach Claude how to do something your way with reusable instructions, scripts, and resources it loads when relevant. [Learn about skills](/docs/skills/overview)
- **Plugins:** Bundle skills, connectors, and more into shareable packages for chat, Cowork, and Claude Code. [Explore plugins](/docs/plugins/overview)
- **Cowork:** Hand Claude a goal on your desktop and come back to completed work, from polished documents to organized files and synthesized research. [Get Cowork](/docs/cowork/overview)
- **Claude Tag:** Add Claude to Slack channels as a teammate your whole team can see, steer, and hand work to. [Set up Claude Tag](/docs/claude-tag/overview)
- **Claude Science:** Run literature reviews, data analyses, and computational workflows in Claude. [Set up Claude Science](/docs/claude-science-in-claude/overview)
- **Claude for M365:** Use Claude inside Word, Excel, PowerPoint, and Outlook, with answers based on your organization's documents. [Set up Claude for M365](/docs/office-agents/overview)
- **Claude on third-party platforms:** Get the full Claude Desktop experience, including Cowork, with model inference through Google Cloud's Agent Platform, Amazon Bedrock, Microsoft Foundry, or a gateway you operate. [Deploy Claude Desktop](/docs/third-party/claude-desktop/overview)
- **Claude for Government:** Set up and manage Claude for your agency, with tenant, organization, seat, and credit administration. [Manage Claude for Government](/docs/government/overview)

**What's new:** the [Cowork changelog](/docs/cowork/changelog) and the [Claude Desktop configuration changelog](/docs/third-party/claude-desktop/configuration-changelog).

## Which product do you need?

Start from what you're trying to do:

“I want Claude to see my files, Slack messages, calendar, or codebase”

Connectorsaccess to your tools and data

[Open](/docs/connectors/getting-started)

“I want Claude to read my Outlook mail and OneDrive files”

Microsoft 365 connectoryour Microsoft 365 data in chat, not the Office apps

[Open](/docs/connectors/microsoft/365)

“I want to turn a document into a slide deck”

Claude for M365drafting decks, docs, and email inside the Office apps

[Open](/docs/office-agents/overview)

“I want Claude to do this task the way my team does it”

Skillsinstructions and scripts for a task

[Open](/docs/skills/overview)

“I want to share a ready-made setup with my whole team”

Pluginsbundled skills and connectors for chat, Cowork, and Claude Code

[Open](/docs/plugins/overview)

“I want my whole channel to see and steer Claude’s work”

Claude TagClaude in your team’s Slack

[Open](/docs/claude-tag/overview)

“I want Claude to run through my own cloud provider”

Claude on third-party platformsClaude Desktop through your cloud provider

[Open](/docs/third-party/claude-desktop/overview)

“I want to build a plugin or connector for other people”

Build for Claudebuild a plugin and list it in Anthropic’s directory

[Open](/docs/build/overview)

“I’m using Claude Code in my terminal”

Claude Code (opens in a new tab)Claude in your terminal and IDE

[Open](https://code.claude.com/docs)

## Create an account

1Go to [claude.ai (opens in a new tab)](https://claude.ai)2Select **Continue with Google** or enter your email address3Follow the prompts to complete registration

All plans have access to the [Connectors Directory](/docs/connectors/directory). Free plans can also add one [custom connector](/docs/connectors/custom/add-unlisted#add-a-connector-by-url). Compare [Claude plans and pricing](https://claude.com/pricing).

Claude for Government access is set up by your agency's administrators, so you don't need to create an account. See the [Claude for Government guide](/docs/government/overview).

## Building with Claude

- [Build for Claude](/docs/build/overview): Build a plugin people use inside Claude and list it in Anthropic’s directory.
- [Claude Platform](https://platform.claude.com): Manage your API access, usage, and billing.
- [Claude API documentation](https://platform.claude.com/docs): API reference, model guides, and prompt engineering.
- [Claude Code](https://code.claude.com/docs): Code with Claude as an agentic tool in your terminal and IDE.
- [Claude Academy](https://academy.claude.com/): Free guided courses with certificates of completion, from everyday Claude use to Cowork, Claude Code, and the API.